Artifacts

Docs, decks, and dashboards that come back yours

Make polished content through a conversation with Claude. Steer and edit it any time, then share or export it.

Claude Design, Claude Slides, and Claude Docs are available on all plans.
Claude Dashboards is in beta on paid plans.
Claude Motion is in beta on Team and Enterprise plans.

01

Show your numbers

Claude Slides · Claude Dashboards (beta) · Claude Motion (beta)

02

Pitch and launch an idea

Claude Design · Claude Docs · Claude Slides · Claude Motion (beta)

03

Keep the team aligned

Claude Docs · Claude Dashboards (beta) · Claude Slides

Edit your way

Edit on the canvas or on your phone, leave a comment for Claude, or ask in the conversation.

Edit with your team

Share a link (private by default) and work on the same doc, deck, design, or dashboard with your team and Claude.

Export it

Export to common formats, including PowerPoint, Google Slides, PDF, MP4, and HTML.

Pass it on

Send visuals, slides, dashboards, and animations to the tools you already use, and keep working on them there.

Start from a spreadsheet, a report, or a live connection to your data platforms or a CRM like Salesforce. Get back the dashboard or deck that tells the story.

Prompt

Pull Q3 pipeline, closed-won, and churn for my accounts from Salesforce and make a 10-slide QBR deck for my regional leadership. Lead with the number against the target, then top wins, top risks, and next quarter's plan. Keep it to one chart per slide.

Made with

  • Claude Slides

Build your QBR deck from your Salesforce data

Connect Salesforce and ask for your readout. You get a deck that leads with the number against target, then top wins, top risks, and next quarter’s plan. Ready to edit.

Start with a rough idea. Get back the deck, mockup, or one-pager that makes the case.

Prompt

Find my weakest revenue month from last year and plan a promo to address it. Draft the strategy, generate the campaign assets in Canva, segment my list in HubSpot, and stage the send. Show me everything before anything goes out.

Made with

  • Claude Design

Plan and stage your next campaign

Start from your numbers in Intuit QuickBooks. Get a promotion plan, branded assets from Canva, and a send staged in HubSpot. You decide what goes out and when.

Collaborate on a single doc, deck, or dashboard you can keep current as things change.

Prompt

Turn our benefits outline into a Field Ops onboarding guide for the hires starting before the portal launch. Show the owner and status for each step, and change the guide when the program does.

Made with

  • Claude Docs

Onboarding guides that stay current

Build from the benefits deck and process docs already in your Google Drive. When your benefits deck changes, ask Claude to update the guide. Everyone keeps the same link.

Artifacts

An artifact is anything Claude makes for you: a design, an animation, a deck, a document, a dashboard, or a small interactive tool. It opens beside your conversation. You can edit it, come back to it, and share it with a link.

Only you can see an artifact until you share it. On Team and Enterprise plans, links stay inside your organization unless an Owner or Primary Owner turns on External sharing in Organization settings > Artifacts. On Free, Pro, and Max plans, you can share with anyone who has the link.

To create an artifact, ask for one in any conversation with Claude, or start from the Artifacts tab, where everything you’ve made is saved.

Claude Design, Claude Slides, and Claude Docs are included in every plan, even the Free plan. Claude Dashboards is in beta on paid plans. Claude Motion is in beta on Team and Enterprise plans. See the pricing page for details.

Claude Design, Claude Slides, and Claude Docs turn on by default on October 15, 2026, except in HIPAA-enabled organizations. Claude Dashboards and Claude Motion stay off until an admin enables them. Admins can manage each one in Organization settings > Artifacts.

Claude Artifacts | Claude by Anthropic